# Market Researcher — managed-agent template

## Overview

Pipeline: sector or theme → industry overview → competitive landscape → peer comps → ideas shortlist → research note. Built from the same source as the [`market-researcher`](../../plugins/agent-plugins/market-researcher) Cowork plugin; this directory is the Managed Agent cookbook for `POST /v1/agents`.

## Deploy

```bash
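export ANTHROPIC_API_KEY=sk-ant-...
# MCP endpoints for the CapIQ and FactSet connectors
export CAPIQ_MCP_URL=... FACTSET_MCP_URL=...
# Run from this directory: the script path is relative to it
../../scripts/deploy-managed-agent.sh market-researcher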
```

## Steering events

See [`steering-examples.json`](./steering-examples.json) for sample events. Kick off a run from a research-queue event, or fan out runs across a coverage map.
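
A minimal sketch of the fan-out case, assuming the coverage map is a plain sector-to-themes mapping. The `fan_out` helper and the sample sectors are hypothetical; each event uses the `Primer: <sector or theme>, angle: <text>` steering-event form, with examples in `steering-examples.json`.

```python
# Hypothetical coverage map: sector -> themes to research.
COVERAGE_MAP = {
    "industrials": ["machinery", "logistics"],
    "utilities": ["renewables"],
}


def fan_out(coverage_map):
    """Yield one steering event per (sector, theme) pair."""
    for sector, themes in coverage_map.items():
        for theme in themes:
            # Steering event form: Primer: <sector or theme>, angle: <text>
            yield f"Primer: {sector}, angle: {theme}"


# Print the events, one per run.
for event in fan_out(COVERAGE_MAP):
    print(event)
```

One event per pair keeps runs independent, so a failed theme can be retried without redoing the rest of the map.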

## Security & handoffs

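Third-party reports and issuer materials are treated as untrusted input. The agent isolates them with three tiers, so the only tier that reads them has no write tools and no connectors: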

| Tier | Touches untrusted docs? | Tools | Connectors |
|---|---|---|---|
| **`sector-reader`** | **Yes** | `Read`, `Grep` only | None |
| `comps-spreader` / Orchestrator | No | `Read`, `Grep`, `Glob`, `Agent` | CapIQ, FactSet (read-only) |
| **`note-writer`** (Write-holder) | No | `Read`, `Write`, `Edit` | None |
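
The table can be read as a set of invariants worth checking before a deploy. This is a sketch, not part of the template: tool and connector names come from the table, while the `TIERS` layout and the `isolation_violations` helper are hypothetical.

```python
# Hypothetical encoding of the tier table; the real agent config may differ.
TIERS = {
    "sector-reader": {
        "untrusted": True,
        "tools": {"Read", "Grep"},
        "connectors": set(),
    },
    "comps-spreader": {  # shares its row with the orchestrator
        "untrusted": False,
        "tools": {"Read", "Grep", "Glob", "Agent"},
        "connectors": {"CapIQ", "FactSet"},
    },
    "note-writer": {
        "untrusted": False,
        "tools": {"Read", "Write", "Edit"},
        "connectors": set(),
    },
}


def isolation_violations(tiers):
    """Return one message per broken isolation rule."""
    problems = []
    for name, tier in tiers.items():
        can_write = bool(tier["tools"] & {"Write", "Edit"})
        # A tier that reads untrusted docs gets Read/Grep only.
        if tier["untrusted"] and tier["tools"] - {"Read", "Grep"}:
            problems.append(f"{name}: extra tools on an untrusted tier")
        # Neither the untrusted tier nor a writing tier gets connectors.
        if (tier["untrusted"] or can_write) and tier["connectors"]:
            problems.append(f"{name}: connectors not allowed")
        # note-writer is the sole Write-holder.
        if can_write and name != "note-writer":
            problems.append(f"{name}: only note-writer may write")
    return problems


print(isolation_violations(TIERS))  # []
```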

`sector-reader` returns length-capped, schema-validated JSON. `note-writer` produces `./out/primer-<sector>.docx` (and a `.pptx` if slides are requested).

**Handoff:** to model a single name surfaced in the ideas shortlist, emit a `handoff_request` for `model-builder`; `scripts/orchestrate.py` routes it as a new steering event.
